# Self-hosted sandboxes have moved

These examples now live in the Claude Quickstarts repo:

**[claude-quickstarts/managed-agents/self-hosted-sandboxes](https://github.com/anthropics/claude-quickstarts/tree/main/managed-agents/self-hosted-sandboxes)**

They are runnable apps rather than notebooks, and runnable apps belong in [claude-quickstarts](https://github.com/anthropics/claude-quickstarts). This repo keeps the notebook demos.

## If you set up the old version

The model is the same: a self-hosted environment is a work queue, and your own compute claims sessions from it. Six things changed in the move:

- Two directories were renamed. `cf/` is now `cloudflare-containers/` and `cf-worker/` is now `cloudflare-worker/`. `daytona/`, `modal/`, and `vercel/` kept their names. The quickstart adds `docker-memory/` and `archil/`.
- The agent and the environment are defined in files and created with [`ant apply`](https://platform.claude.com/docs/en/cli-sdks-libraries/cli/apply). The five webhook-started providers share one agent and environment pair, in `webhook-demo/`. You no longer create the environment by hand in the Console, but you still mint its environment key there.
- `docs/usage-guide.md` and `docs/upgrade-guide.md` are gone. Each provider's README is its own runbook: set up, deploy, register the webhook, test.
- On Daytona, Modal, and Vercel, the sandbox no longer holds the environment key. Each sandbox gets a per-session secret instead, and a work item that arrives without one is refused. `cloudflare-containers/` still has to pass the key into the container, so it refuses all work until you set `ALLOW_ENVIRONMENT_KEY_IN_SANDBOX`. Its README says when that trade-off is acceptable.
- The minimum SDK version moved from 0.97 to 0.124 for both `@anthropic-ai/sdk` and `anthropic`, because 0.124 is where per-session secrets arrived.
- The `docker/` image here bundled `pymongo` for the MongoDB Atlas cookbook. That image stayed in this repo but moved to [`mongodb_on_cma/self_hosted_sandbox/`](../mongodb_on_cma/self_hosted_sandbox/), next to the rest of that notebook's support code. The quickstart's `docker/` is the general-purpose version without `pymongo`.
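
The credential change can make a ported setup refuse work, so here is a minimal sketch of the rule as described above. It is not the quickstart's code: `sandbox_credential`, `WorkRefused`, and the parameter names are hypothetical. It covers only the four providers whose rule is spelled out above.

```python
from typing import Mapping, Optional

# Providers whose sandboxes get a per-session secret instead of the environment key.
PER_SESSION_PROVIDERS = {"daytona", "modal", "vercel"}


class WorkRefused(Exception):
    """Hypothetical: raised when a work item should not be started."""


def sandbox_credential(
    provider: str,
    session_secret: Optional[str],
    environment_key: str,
    env: Mapping[str, str],
) -> str:
    """Hypothetical helper: return the credential the sandbox receives, or refuse."""
    if provider in PER_SESSION_PROVIDERS:
        # Fail closed: a work item without a per-session secret is refused.
        if not session_secret:
            raise WorkRefused("work item has no per-session secret")
        return session_secret

    if provider == "cloudflare-containers":
        # Opting in means setting the switch to "true".
        if env.get("ALLOW_ENVIRONMENT_KEY_IN_SANDBOX") != "true":
            raise WorkRefused('ALLOW_ENVIRONMENT_KEY_IN_SANDBOX is not set to "true"')
        return environment_key

    raise ValueError(f"no rule sketched for provider {provider!r}")


# Placeholder values, for illustration only.
print(sandbox_credential("modal", "session-secret", "env-key", {}))  # session-secret
```

Both branches refuse by default, so in this sketch the environment key reaches a sandbox only after an explicit opt-in.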
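
To check whether an existing install of the Python `anthropic` package meets the new 0.124 minimum, compare version components as integers: as strings or decimals, 0.97 sorts above 0.124. A minimal sketch, where `meets_floor` is a hypothetical helper that assumes versions start with `major.minor` and ignores pre-release suffixes:

```python
import re
from importlib.metadata import PackageNotFoundError, version

SDK_FLOOR = (0, 124)  # minimum (major, minor) listed above


def meets_floor(installed: str) -> bool:
    """Hypothetical helper: compare major.minor numerically against SDK_FLOOR."""
    # Assumption: the version string starts with "major.minor"; the rest is ignored.
    match = re.match(r"(\d+)\.(\d+)", installed)
    if match is None:
        raise ValueError(f"unrecognized version: {installed!r}")
    return (int(match[1]), int(match[2])) >= SDK_FLOOR


try:
    installed_version = version("anthropic")
except PackageNotFoundError:
    print("anthropic is not installed")
else:
    status = "ok" if meets_floor(installed_version) else "upgrade needed"
    print(f"anthropic {installed_version}: {status}")
```

The same numeric comparison applies to the installed version of `@anthropic-ai/sdk`.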

The last version of the code that lived here is at commit [`a4b0d89`](https://github.com/anthropics/claude-cookbooks/tree/a4b0d89061bc65769fea7947c080b3b11d938515/managed_agents/self_hosted_sandboxes).
